# Earnings Reviewer — managed-agent template

## Overview

Pipeline: earnings call + filings → model update → note draft. This template shares its source with the [`earnings-reviewer`](../../plugins/agent-plugins/earnings-reviewer) Cowork plugin; this directory is the Managed Agent cookbook for `POST /v1/agents`.

## Deploy

```bash
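# API key and MCP connector URLs (replace each ... with your own value)
export ANTHROPIC_API_KEY=sk-ant-...
export FACTSET_MCP_URL=... DALOOPA_MCP_URL=...
# Run from this directory; the script path is relative to it
../../scripts/deploy-managed-agent.sh earnings-reviewer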
```
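
To catch a missing variable before deploying, a small preflight check can help. This is a minimal sketch: `require_env` is a hypothetical helper (not part of this repo), and the deploy script may already run its own checks.

```bash
# Hypothetical helper: report each named variable that is unexported or empty.
require_env() {
  local name missing=0
  for name in "$@"; do
    # printenv sees only exported variables, which is what a child script inherits.
    if [ -z "$(printenv "$name")" ]; then
      echo "missing: $name" >&2
      missing=1
    fi
  done
  return "$missing"
}
```

Usage: `require_env ANTHROPIC_API_KEY FACTSET_MCP_URL DALOOPA_MCP_URL && ../../scripts/deploy-managed-agent.sh earnings-reviewer`.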

## Steering events

See [`steering-examples.json`](./steering-examples.json) for example events. To run a whole coverage list, fan out from your orchestration layer with one session per ticker.
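
A minimal sketch of that fan-out, assuming the coverage list has one ticker per line. `start_session` and `fan_out` are hypothetical names and the tickers are placeholders; replace the `start_session` stub with whatever call your orchestration layer uses to open a session.

```bash
# Hypothetical stub: stands in for your orchestration layer's session call.
start_session() {
  echo "session started: $1"
}

# Hypothetical helper: read tickers from stdin, start one session per ticker.
fan_out() {
  local ticker pid pids="" failed=0
  # The second test keeps a final line that has no trailing newline.
  while IFS= read -r ticker || [ -n "$ticker" ]; do
    case "$ticker" in ''|\#*) continue ;; esac  # skip blanks and comments
    start_session "$ticker" </dev/null &        # run sessions in parallel
    pids="$pids $!"
  done
  # Wait on each PID so that one failed session fails the whole run.
  for pid in $pids; do
    wait "$pid" || failed=1
  done
  return "$failed"
}

# Placeholder tickers; output order may vary because sessions run in parallel.
printf '%s\n' AAAA BBBB | fan_out
```

The sketch starts every session at once, so a long coverage list would likely need a concurrency limit.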

## Security & handoffs

Transcripts and press releases are untrusted input, so the agent isolates them across three tiers:

| Tier | Touches untrusted docs? | Tools | Connectors |
|---|---|---|---|
| **`transcript-reader`** | **Yes** | `Read`, `Grep` only | None |
| `model-updater` / Orchestrator | No | `Read`, `Grep`, `Glob`, `Agent` | FactSet, Daloopa (read-only) |
| **`note-writer`** (Write-holder) | No | `Read`, `Write`, `Edit` | None |

`transcript-reader` returns length-capped, schema-validated JSON. `note-writer` produces `./out/note-<ticker>.docx` and the updated model at `./out/model-<ticker>.xlsx`.

**Handoff:** to rebuild a DCF after an earnings-driven thesis change, emit a `handoff_request` for `model-builder`; `scripts/orchestrate.py` routes it as a new steering event.
